AI's impact and your discipline
This video examines how AI affects curriculum, pedagogy, and assessment differently in each discipline. It emphasizes that your disciplinary expertise (your understanding of your field's core values, methods, and ways of thinking) is essential for navigating these disruptions.

The video explores three key questions: What gets automated in your field? Where does human-AI partnership add the most value? How do we prepare students to manage and remain accountable for AI systems in their future careers?

It also acknowledges that disruption isn't uniform: your curriculum may stay stable while your assessments transform, or your pedagogy may evolve while core content remains constant. The video provides frameworks for analyzing these impacts. Some disruptions are opportunities to leverage and others are problems to solve, and your expertise determines which is which.
Key takeaways
- AI impacts curriculum, pedagogy, and assessment differently across disciplines
- Your disciplinary, pedagogical, and assessment expertise is the foundation for meaningful AI integration
- It is crucial to understand what gets automated, where partnership adds value, and how to maintain accountability
- Patterns of impact and disruption vary: some areas transform while others remain stable
- AI Fluency amplifies rather than replaces disciplinary expertise
Exercises
This exercise helps you systematically analyze AI's impact on your discipline and articulate your position. The estimated time is only a guide, so take your time and make your conversations meaningful.
Exploring AI's Impact on Your Curriculum
Estimated time: 10 minutes.
Start a conversation with Claude (or continue one from a previous lesson).
Setting up the conversation:
- Provide the AI with the transcripts from this course
- Share your teaching and disciplinary context, and explain that you're analyzing AI's impact on your specific discipline
- Tell the AI you'll be creating a position paper that articulates your perspective on these changes
Exploring curriculum disruption:
- Explore with the AI which routine tasks in your field are already automated by AI or are likely to be automated soon
- Discuss how this automation may make particular foundational concepts more or less important for students
- Work through specific cases in which students might ask "Why learn XYZ when AI can do it?" and develop compelling, discipline-specific answers
- Identify which human skills become even more crucial as AI handles routine work
- Consider where human-AI collaboration could add the most value in your field
- Discuss what new competencies students need to work effectively with AI in your discipline
What's next
In the next lesson, we'll focus on using your disciplinary knowledge to tailor the AI Fluency Framework to your field. You'll work with colleagues to develop discipline-specific applications of the 4Ds.