You've reached the final quiz for Teaching AI Fluency. Its 12 questions revisit how to teach the 4Ds, the Delegation-Diligence and Description-Discernment loops, and the course's assessment and assignment strategies. A score of 80% or higher passes. Once you pass, your completion badge is added to your account, where you can view it and share a verifiable link.
Course quiz
Quiz, 9 min