Designing assignments for AI Fluency
This video focuses on designing assignments that help students both develop and demonstrate AI Fluency. It emphasizes three key principles: authenticity (creating assignments that mirror real-world AI collaboration), iteration (building in opportunities for refinement so that students can show growth), and pedagogical transparency (being clear that you assess the collaboration process, not just the outputs).

The video presents three types of assignments: outcome-based (such as improving AI outputs or comparing different AI systems), process-based (such as annotated chat logs or recorded narrations), and reflection-based (such as learning journals or personal policy statements).

It also offers practical strategies for managing the larger volume of content that AI-enhanced assignments generate, including using detailed rubrics, emphasizing peer review, holding lightning-round conferences, and selectively sampling student work.
Key takeaways
- Effective AI Fluency assignments emphasize authenticity, iteration, and pedagogical transparency
- Outcome-based assignments focus on products but also reveal collaboration skills
- Process-based assignments make invisible decision-making visible through documentation
- Reflection-based assignments develop metacognitive awareness but need variety to avoid fatigue
- Managing the increased volume of student work requires strategies such as rubrics, peer review, and selective sampling
Exercises
This exercise helps you create a comprehensive assignment that develops and assesses AI Fluency.
Assignment Architecture
Estimated time: 10 minutes.
Continue your conversation with the AI from Exercise 1 about assessment design.
Connecting to your rubric:
- Reference the rubric you just created and the competencies it emphasizes
- Discuss with the AI what type of assignment or component would best allow students to demonstrate these competencies
- Consider whether you want to focus on outcome, process, reflection, or a combination
- Explore how this assignment fits within your broader course structure
Selecting assignment components:
- With the AI, review the different assignment components discussed in the videos
- Choose 2-3 components that work together coherently for your purposes
- Adapt these components to feel natural within your course context
- Ensure the workload is manageable for both you and your students
- Work with the AI to ensure the assignment mirrors real-world AI collaboration in your field
- Build in genuine problems where partnering with AI adds value
Lesson reflection
- What challenges do you anticipate in implementing these assessments?
- How will you communicate the value of process and reflection to students?
What's next
In the next lesson, we'll examine AI's specific impact on curriculum, pedagogy, and assessment in your field.