The Description-Discernment loop

Lesson 3 · 30 min

In this lesson

By the end, you’ll be able to:
  • Help students leverage the Delegation-Diligence loop for responsible design and decision making

Summary

This video examines the Description-Discernment loop: the moment-to-moment craft of building cognitive environments where humans and AI work together effectively. The loop moves students beyond single prompts to sustained conversations, teaching them to build shared context and understanding with AI. The video presents Product, Process, and Performance as three lenses on collaboration: what we're creating, how we're approaching it, and how we're interacting.

Students often arrive thinking in terms of "prompt tricks," but they need a more sophisticated understanding of how to build a genuine collaborative relationship with AI. The video offers strategies for teaching students to build cognitive environments, including designing assignments that require multiple interactions over time, sharing your own AI collaboration process, and encouraging students to document how their interactions evolve.

It concludes by showing how the two loops work together: Delegation-Diligence sets the strategic direction, and Description-Discernment fills that container with rich, iterative interaction.

Key takeaways

  • The Description-Discernment loop turns AI interaction from a series of commands into conversations that use context to build cognitive environments
  • Product, Process, and Performance operate as different lenses for understanding the same collaborative process
  • Teaching this loop means helping students move beyond automation to genuine augmentation
  • Successful cognitive environments include shared vocabulary, established interaction patterns, and mechanisms for building on previous exchanges
  • The two loops work as nested systems: strategic decisions create the container that tactical interactions fill

Exercises

This exercise helps you create a concrete lesson plan for teaching the Description-Discernment loop.

Creating Your Loop Scenario

Estimated time: 10 minutes.

Continue the conversation from Exercise 2, and tell your AI partner that you are designing a lesson focused on the Description-Discernment loop, using the same scenario as in the previous exercise.

Developing a scenario for your students:

  • Discuss with the AI the need to shift from the Delegation-Diligence loop to the Description-Discernment loop
  • Work with the AI to create scenario elements that help students explore how Product, Process, and Performance descriptions evolve through Discernment and iteration
  • Plan how students will document the evolution of their shared context with AI

Reflection

  • Which approaches best fit your learning objectives for your students?
  • Which approaches best fit your personal teaching style and preferences?

What's next

In the next lesson, we'll explore how to assess AI Fluency in your students. You'll learn to apply outcome, process, and reflection-based assessment strategies and create rubrics that capture the 4D competencies.