Welcome & approaches to teaching AI Fluency

Lesson 1 · 30 min

In this lesson

By the end, you’ll be able to:

  • Select and adapt teaching approaches for teaching the AI Fluency Framework to your students
  • Design learning experiences using linear, non-linear, focused, or loop-based approaches

Summary

This video welcomes educators who have already been working with the AI Fluency Framework and are ready to teach it to others. It covers the structure of the course and introduces four distinct approaches for teaching the framework:

  • The linear approach: moving step by step from Delegation through Description and Discernment to Diligence
  • The non-linear approach: starting anywhere and moving flexibly between competencies
  • The focused approach: diving deep into a single competency
  • The two-loops approach: teaching the framework as nested strategic and tactical processes

The video emphasizes that the AI Fluency Framework operates on two levels: it describes what happens when people work with AI, and it guides them toward better practices. Understanding this dual nature is crucial for teaching, because students need to grasp both how AI interactions work and how to improve them.

Key takeaways

  • The AI Fluency Framework serves as both a descriptive model and a normative guide for AI interaction
  • Four teaching approaches offer different entry points suited to different student contexts and learning objectives
  • The linear approach works best for beginners who need structure and sequential building of skills
  • More experienced students benefit from non-linear or loop-based approaches that reflect real-world complexity, or focused approaches that provide greater depth
  • Your choice of approach should match your students' readiness, available time, and learning goals

Exercises

This exercise helps you establish your teaching context and explore how each approach might work for your students.

Mapping Your Teaching Context

Estimated time: 10 minutes.

Start a conversation with Claude. (For convenience, we refer to Claude in many of these examples, but nothing in this course requires you to use a specific language model or a particular company’s product. You can work with your preferred AI assistant, or with a combination of several models or products.)

Before you begin:

  • Share the fluency summary attached to this lesson with the AI so it knows which framework you mean
  • Share the video transcripts (see Lesson 1 resources) with the AI so it understands the four teaching approaches

Opening the conversation:

  • Begin by explaining that you're an educator preparing to teach the AI Fluency Framework
  • Share essential information about your teaching situation and course details
  • Describe your students' backgrounds (protecting personal data, of course), their typical experience with AI, and their motivations for learning
  • Discuss any specific constraints you face, such as limited class time, technology access, or institutional policies

Key areas to explore with the AI:

  • Ask the AI to help you think through what makes your teaching context unique
  • Discuss your students' likely strengths and challenges when learning about AI collaboration
  • Explore what success would look like for your students after completing your instruction
  • Consider what resources and support systems you have available

Create a teaching context document:

  • Ask the AI to synthesize this discussion into a structured summary of your teaching context
  • Review this summary to ensure it captures all essential elements
  • Save this document and reuse it to quickly establish context when you start new teaching conversations with your AI partner (such as those in Lessons 2 and 3)
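
Pasting the saved document into a new chat is all you need. If you are comfortable with a little scripting, though, here is a minimal sketch of one way to reuse it: combine the framework summary, your teaching context, and your current request into a single opening message. The function name, section labels, and placeholder text are illustrative assumptions, not part of the course materials.

```python
# Hypothetical helper: the name and section labels are illustrative assumptions.
def build_opening_message(framework_summary: str, teaching_context: str, request: str) -> str:
    """Combine saved context and a new request into one opening message."""
    sections = [
        ("AI Fluency Framework summary", framework_summary),
        ("My teaching context", teaching_context),
        ("What I need help with", request),
    ]
    # Start by stating your role, as the exercise suggests.
    parts = ["I'm an educator preparing to teach the AI Fluency Framework."]
    for label, text in sections:
        # Skip any section left blank so the message has no empty headings.
        if text.strip():
            parts.append(f"{label}:\n{text.strip()}")
    # Separate sections with a blank line.
    return "\n\n".join(parts)


# Placeholder inputs (assumptions): replace them with your own saved text.
message = build_opening_message(
    framework_summary="[paste the fluency summary here]",
    teaching_context="[paste your teaching context document here]",
    request="Help me choose a teaching approach for my students.",
)
print(message)
```

Because the result is plain text, you can paste it into whichever AI assistant you prefer. Between conversations, usually only the request changes.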

What's next

In the next lesson, we'll explore the Delegation-Diligence loop, a framework for responsible design and decision-making in AI collaboration.